# Browser Toolset Quickstart

A minimal example of Claude's browser toolset (`browser_toolset_20260801`) over the Chrome DevTools Protocol (CDP), in Python and TypeScript. You declare one toolset entry in `tools`. The model calls each browser action (`navigate`, `read_page`, `left_click` and the rest) as its own tool, and a driver runs those calls in a browser.

The driver is a few hundred lines. It controls one Chromium tab over CDP and implements five of the toolset's tools. It shows the interface and is not production code.
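
The split between model and driver can be pictured with a minimal sketch: a call names a tool, and the driver either runs it or the call is refused. `TinyDriver`, `run_call`, the `url` argument and the message text are hypothetical. The `tool_use` / `tool_result` dictionaries are simplified, and in the real example the SDK does this routing for you.

```python
from typing import Any


class TinyDriver:
    """Hypothetical stand-in for a driver, not the SDK's abstract toolset."""

    implemented = {"navigate"}

    def __init__(self) -> None:
        self.url = "about:blank"  # assumption: the empty tab's address

    def navigate(self, url: str) -> str:
        # A real driver would send CDP commands here; this only records the URL.
        self.url = url
        return f"Navigated to {url}"


def run_call(driver: TinyDriver, call: dict[str, Any]) -> dict[str, Any]:
    """Hypothetical router: one tool_use in, one tool_result out."""
    name = call["name"]
    if name in driver.implemented:
        text, is_error = getattr(driver, name)(**call["input"]), False
    else:
        text, is_error = f"{name} is not implemented", True
    return {
        "type": "tool_result",
        "tool_use_id": call["id"],
        "content": text,
        "is_error": is_error,
    }


driver = TinyDriver()
answered = run_call(
    driver,
    {"type": "tool_use", "id": "a", "name": "navigate", "input": {"url": "https://example.com"}},
)
refused = run_call(driver, {"type": "tool_use", "id": "b", "name": "scroll", "input": {}})
print(answered["is_error"], refused["is_error"])  # False True
```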

| File | What it is |
| --- | --- |
| `run.py` / `run.ts` | The quickstart: builds the example driver, hands it to the tool runner and prints the model's messages. Start here. |
| `exercise.py` / `exercise.ts` | The same toolset driven without a model: sends the calls a model would send against a local page and prints what the model would see. |
| `cdp_browser.py` / `cdp-browser.ts` | The example driver: a subclass of the SDK's abstract browser toolset, one Chromium tab over raw CDP. |

> [!WARNING]
> The pages the model visits affect what it does next. Run this against a throwaway browser profile inside a sandbox with egress controls, not against your everyday browser.
>
> Before you point it at anything else, read "Running a browser toolset safely" in the SDK's tool helper docs: [Python](https://github.com/anthropics/anthropic-sdk-python/blob/main/browser-toolset.md#running-a-browser-toolset-safely), [TypeScript](https://github.com/anthropics/anthropic-sdk-typescript/blob/main/browser-toolset.md#running-a-browser-toolset-safely).

## Install

You need:

- an Anthropic API key in `ANTHROPIC_API_KEY`;
- an Anthropic SDK with the browser toolset helpers: `anthropic` 2.0 or later in Python (`anthropic.tools.browser`), `@anthropic-ai/sdk` 1.0 or later in TypeScript (`@anthropic-ai/sdk/helpers/beta/toolsets`). `requirements.txt` and `package.json` pin them;
- Python 3.10+ or Node.js 20+;
- a Chromium binary, from `CHROME_PATH` or `google-chrome` / `chromium` on your `PATH`. Ubuntu's snap-packaged Chromium cannot open a profile under `/tmp`, so on Ubuntu install Google Chrome's `.deb` or point `CHROME_PATH` at a non-snap build.

```bash
cd browser-toolset/python
python -m venv .venv && source .venv/bin/activate
pip install -r requirements.txt
```

```bash
cd browser-toolset/typescript
npm install
```
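
To check that a browser can be found before you run anything, a minimal sketch of a check follows. `find_chromium` is a hypothetical helper that looks in the places the requirements list names: `CHROME_PATH`, and `google-chrome` / `chromium` on your `PATH`.

```python
import os
import shutil
from collections.abc import Mapping
from typing import Optional


def find_chromium(env: Mapping[str, str] = os.environ) -> Optional[str]:
    """Hypothetical helper: return a browser path, or None if none is found."""
    explicit = env.get("CHROME_PATH")
    if explicit:
        return explicit
    for name in ("google-chrome", "chromium"):
        found = shutil.which(name, path=env.get("PATH", ""))
        if found:
            return found
    return None


print(find_chromium() or "no Chromium found: set CHROME_PATH")
```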

## Run

```bash
python run.py "Open example.com and tell me the heading"          # Python
npm run start -- "Open example.com and tell me the heading"       # TypeScript
```

All the arguments together are the task. `run.ts` reads no options, so even `--help` goes to the model. `run.py` answers `--help` itself.

`run` prints each of the model's messages as it arrives: its tool calls, then its final answer. It relies only on the SDK's abstract toolset, so another driver works the same way: build it, pass it in `tools`, loop over the tool runner, and close the driver when the loop ends.
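
A minimal sketch of those four steps, with stand-ins so it runs without an API key or a browser. `FakeDriver` and `fake_runner` are hypothetical, not SDK names; `close()` matches the method on the SDK's abstract toolset, and `run.py` has the real calls.

```python
from collections.abc import Callable, Iterator
from contextlib import closing


class FakeDriver:
    """Hypothetical driver: only records whether it was closed."""

    def __init__(self) -> None:
        self.closed = False

    def close(self) -> None:
        self.closed = True


def fake_runner(task: str, tools: list) -> Iterator[str]:
    """Hypothetical tool runner: yields canned messages instead of calling a model."""
    yield f"tool call for: {task}"
    yield "final answer"


def run(task: str, driver: FakeDriver, runner: Callable[..., Iterator[str]]) -> None:
    # closing() calls driver.close() on exit, whether the loop ends or raises.
    with closing(driver):
        for message in runner(task, tools=[driver]):
            print(message)


driver = FakeDriver()
run("Open example.com and tell me the heading", driver, fake_runner)
print(driver.closed)  # True
```

Closing in a `with` block (or `finally`) means an error mid-loop does not leave the browser running.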

`run` passes the toolset an example URL policy (`example_policy` in `run.py`, `examplePolicy` in `run.ts`). The policy admits only the empty tab and http(s) pages on the hosts in `ALLOWED_DOMAINS`, subdomains included. It shows where a policy goes and is not a production policy. The SDK guide linked above covers what yours needs.
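
A minimal sketch of that rule, not a copy of `example_policy`. The name `admits`, its signature, `about:blank` as the empty tab and the backslash check are assumptions; the SDK defines the signature a real policy takes.

```python
from urllib.parse import urlsplit


def admits(url: str, allowed: list[str]) -> bool:
    """Hypothetical policy: the empty tab, or http(s) on an allowed host."""
    if url == "about:blank":  # assumption: the empty tab's address
        return True
    if "\\" in url:
        # Browsers read "\" as "/" in http(s) URLs and urlsplit does not,
        # so the two could disagree about the host. Refuse such URLs.
        return False
    try:
        parts = urlsplit(url)
    except ValueError:  # for example, an unclosed IPv6 bracket
        return False
    if parts.scheme not in ("http", "https"):
        return False
    host = parts.hostname or ""  # lower-cased, without port or credentials
    return any(host == domain or host.endswith("." + domain) for domain in allowed)


allowed = ["example.com", "iana.org"]
print(admits("https://www.iana.org/domains", allowed))  # True
print(admits("https://notexample.com/", allowed))  # False
print(admits("file:///etc/hosts", allowed))  # False
```

The leading dot in the suffix test is what keeps `notexample.com` out while letting `www.example.com` in.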

A `confirm` hook, which asks a person before a tool runs, goes in the same place: the toolset's `confirm` option. The example driver enables no tool that needs one.
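
As a rough sketch, such a hook could prompt on the terminal and refuse by default. `make_confirm` is this example's own helper. The hook it builds takes a `BetaConfirmContext` and returns `True` to run the call or `False` to refuse it.

```python
import json
from collections.abc import Callable
from types import SimpleNamespace

from anthropic.tools.browser import BetaConfirmContext


def make_confirm(ask: Callable[[str], str] = input) -> Callable[[BetaConfirmContext], bool]:
    """Hypothetical factory; `ask` is injectable so the hook can run unattended."""

    # The hook gets the call's context and returns a bool.
    def confirm(context: BetaConfirmContext) -> bool:
        try:
            reply = ask(f"Allow {context.member} {json.dumps(context.input.to_dict())}? [y/N] ")
        except EOFError:  # stdin is closed, so nobody can approve
            return False
        return reply.strip().lower() == "y"

    return confirm


approve = make_confirm(ask=lambda prompt: "y")
decline = make_confirm(ask=lambda prompt: "")
stub = SimpleNamespace(member="some_tool", input=SimpleNamespace(to_dict=dict))  # stand-in for the context
print(approve(stub), decline(stub))  # True False
```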

| Variable | Effect |
| --- | --- |
| `ALLOWED_DOMAINS` | Comma-separated hosts the model may visit, subdomains included. Default: `example.com,iana.org`. Set but empty, it admits no host. |
| `HEADLESS` | Set to `0` to watch the browser. Chromium opens with two tabs: its own blank start-up tab and the one the driver works in. |
| `CHROME_PATH` | A specific Chromium binary. |
| `MODEL` | The model to run. |
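
`ALLOWED_DOMAINS` treats "unset" and "set but empty" differently. A minimal sketch of one way to read it, with a hypothetical helper name:

```python
from collections.abc import Mapping


def allowed_domains(env: Mapping[str, str]) -> list[str]:
    """Hypothetical helper; pass os.environ in a real script."""
    # The default applies only when the variable is missing, not when it is "".
    raw = env.get("ALLOWED_DOMAINS", "example.com,iana.org")
    # Blanks are dropped, so an empty value gives no hosts.
    return [host for host in raw.split(",") if host]


print(allowed_domains({}))  # ['example.com', 'iana.org']
print(allowed_domains({"ALLOWED_DOMAINS": ""}))  # []
```

Writing `env.get("ALLOWED_DOMAINS") or default` instead would turn the empty value back into the default hosts.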

## Exercise the toolset without a model

`exercise` needs no API key. It serves a small page on localhost and launches the driver with a policy that admits only that page. Then it sends the calls a model would send, through the entry point the tool runner uses:

```bash
python exercise.py        # Python
npm run exercise          # TypeScript
```

It prints each `tool_result` as the model would see it. Four calls are answered: `navigate`, `read_page`, a `left_click` on a `ref_N` from the read, and `get_page_text`, which shows what the click did. Two are refused with `is_error`: a `navigate` to the same page addressed as `127.0.0.1`, which the policy does not admit, and a `wait` longer than 30 seconds. The script exits non-zero if any call comes back differently.
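
One way to write such a pass/fail check is to compare each result's `is_error` flag with an expected value. A minimal sketch, where `exit_code` is a hypothetical helper and the result dictionaries are sample data:

```python
from typing import Any

# (tool, expected is_error), in the order the calls are listed above.
EXPECTED = [
    ("navigate", False),
    ("read_page", False),
    ("left_click", False),
    ("get_page_text", False),
    ("navigate", True),  # same page, addressed as 127.0.0.1
    ("wait", True),  # longer than 30 seconds
]


def exit_code(results: list[dict[str, Any]]) -> int:
    """Hypothetical check: 0 if every result matches EXPECTED, else 1."""
    if len(results) != len(EXPECTED):
        return 1
    for (tool, want_error), result in zip(EXPECTED, results):
        # A result without the flag counts as answered.
        if bool(result.get("is_error")) != want_error:
            print(f"unexpected outcome for {tool}")
            return 1
    return 0


results = [{}, {}, {}, {}, {"is_error": True}, {"is_error": True}]
print(exit_code(results))  # 0
```

A script would hand the return value to `sys.exit`.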

## What the example driver implements, and what it leaves out

Implemented: `navigate` (to a URL; returns once the document is parsed), `read_page` (headings, links, buttons and form controls, each with a `ref_N`), `left_click` (by ref or by coordinate), `get_page_text` and `wait`, plus the `browser_state` report of its one tab. The SDK supplies the rest: the tool schemas, the URL checks that wrap your policy, the refusal of tools the driver doesn't implement, and the tool runner.
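
For a sense of what "raw CDP" means here, a minimal sketch of CDP messages for a left click. `Input.dispatchMouseEvent` is a CDP method. The helper names, the coordinates and the table from `ref_N` to a point are the sketch's own. The sketch only builds the messages and opens no WebSocket.

```python
import itertools
import json
from typing import Any, Union

Point = tuple[float, float]
_ids = itertools.count(1)


def command(method: str, **params: Any) -> str:
    """One CDP command; the browser's reply carries the same id."""
    return json.dumps({"id": next(_ids), "method": method, "params": params})


def click_commands(target: Union[str, Point], refs: dict[str, Point]) -> list[str]:
    """Hypothetical helper: a left click is a press followed by a release."""
    # A string target is looked up in the sketch's table of points.
    x, y = refs[target] if isinstance(target, str) else target
    return [
        command("Input.dispatchMouseEvent", type=kind, x=x, y=y, button="left", clickCount=1)
        for kind in ("mousePressed", "mouseReleased")
    ]


refs = {"ref_1": (120.0, 48.0)}  # sample data
for message in click_commands("ref_1", refs):
    print(message)
```

Stored points go stale when the layout shifts, so looking the element up again at click time is the safer choice.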

Left out:

- every other tool: screenshots, scrolling, typing, form input, find, tabs, uploads and downloads, console and network reads, JavaScript execution;
- modifier keys on clicks and more than one tab;
- recovery from a page that stops answering, including one that opens a dialog (alert, confirm, prompt): every later call, `navigate` included, fails after 60 seconds;
- request interception. The URL policy judges the address the model asks for, not the browser's own requests. A redirect, or an image or script on an allowed page, can still reach a host the policy would refuse. Block those with egress rules;
- handling for a page that replaces itself by script before its document is parsed: `navigate` waits for a document that never arrives and gives up after 30 seconds;
- waiting for a navigation started by a click or a page script: the next read can fail once or return the old page, and the model has to read again or wait;
- cleanup after Ctrl-C: in TypeScript the temporary profile directory is left behind.

A production driver needs most of this list. The SDK guide linked above covers each part.
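
The request interception gap is easy to reproduce. In this minimal sketch `urllib` stands in for the browser, and the local server, its paths and the one-page `policy` are hypothetical. The policy approves the requested address, and a redirect then lands on an address it would have refused.

```python
import threading
import urllib.request
from http.server import BaseHTTPRequestHandler, HTTPServer


class Handler(BaseHTTPRequestHandler):
    """Hypothetical site: /allowed redirects to /refused."""

    def do_GET(self) -> None:
        if self.path == "/allowed":
            self.send_response(302)
            self.send_header("Location", "/refused")
        else:
            self.send_response(200)
        self.send_header("Content-Length", "0")
        self.end_headers()

    def log_message(self, *args) -> None:
        pass  # keep request logs off stderr


server = HTTPServer(("127.0.0.1", 0), Handler)  # port 0: any free port
threading.Thread(target=server.serve_forever, daemon=True).start()
requested = f"http://127.0.0.1:{server.server_port}/allowed"


def policy(url: str) -> bool:
    """Hypothetical policy: admits exactly one page."""
    return url == requested


# An empty ProxyHandler keeps proxy environment variables out of the request.
opener = urllib.request.build_opener(urllib.request.ProxyHandler({}))
try:
    with opener.open(requested, timeout=5) as response:  # follows the redirect
        final = response.geturl()
finally:
    server.shutdown()
    server.server_close()

print(policy(requested), policy(final))  # True False
```

Checking `final` afterwards is too late, because the request has already been sent. Egress rules stop it before it reaches another host.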
